# Changelog

## [1.0.6](https://github.com/anthropics/anthropic-sdk-csharp/compare/Aws-v1.0.5...Aws-v1.0.6) (2026-12-21)

### Chores

* **internal:** share the AWS sign-in code between the AWS and Bedrock Mantle clients

## [1.0.5](https://github.com/anthropics/anthropic-sdk-csharp/compare/Aws-v1.0.4...Aws-v1.0.5) (2026-12-14)

### Bug Fixes

* **aws:** make signed GET requests work on .NET Framework

  With SigV4 on .NET Framework, GET calls such as `Models.List` and `Files.List` threw `ProtocolViolationException` because the client attached an empty request body. GET requests are now sent without a body.
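
A minimal sketch of the idea, assuming a hypothetical `BuildRequest` helper and a placeholder URL (neither is part of the SDK): leave `Content` unset for GET, since .NET Framework rejects a GET that carries any content object, even a zero-length one.

```csharp
using System;
using System.Net.Http;

// Hypothetical helper for illustration; not the SDK's implementation.
static HttpRequestMessage BuildRequest(HttpMethod method, Uri uri, byte[] body)
{
    var request = new HttpRequestMessage(method, uri);

    // Attach content only for non-GET methods; a GET keeps Content == null.
    if (method != HttpMethod.Get)
    {
        request.Content = new ByteArrayContent(body);
    }

    return request;
}

// Placeholder URL.
var uri = new Uri("https://example.com/v1/models");
var get = BuildRequest(HttpMethod.Get, uri, Array.Empty<byte>());
var post = BuildRequest(HttpMethod.Post, uri, Array.Empty<byte>());

Console.WriteLine(get.Content is null);  // True
Console.WriteLine(post.Content is null); // False
```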

## [1.0.4](https://github.com/anthropics/anthropic-sdk-csharp/compare/Aws-v1.0.3...Aws-v1.0.4) (2026-12-10)

### Bug Fixes

* **deps:** require System.Text.Json 10.0.16

  This version fixes CVE-2026-128145. An app that pins System.Text.Json, System.Text.Encodings.Web or System.IO.Pipelines below 10.0.16 gets build error NU1605 until it raises the pin. On .NET Framework, this also applies to Microsoft.Bcl.AsyncInterfaces.
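
A sketch of the raised pins, assuming an SDK-style project file that references these packages directly. Only the packages your app already pins need an entry.

```xml
<!-- Assumption: SDK-style .csproj with direct pins on these packages. -->
<ItemGroup>
  <PackageReference Include="System.Text.Json" Version="10.0.16" />
  <PackageReference Include="System.Text.Encodings.Web" Version="10.0.16" />
  <PackageReference Include="System.IO.Pipelines" Version="10.0.16" />
</ItemGroup>

<!-- Applies only when building for .NET Framework. -->
<ItemGroup Condition="'$(TargetFrameworkIdentifier)' == '.NETFramework'">
  <PackageReference Include="Microsoft.Bcl.AsyncInterfaces" Version="10.0.16" />
</ItemGroup>
```

NU1605 is NuGet's package-downgrade check: it fires when a direct reference is lower than the version a dependency requires.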

## [1.0.3](https://github.com/anthropics/anthropic-sdk-csharp/compare/Aws-v1.0.2...Aws-v1.0.3) (2026-12-07)

### Bug Fixes

* **deps:** require System.Text.Json 10.0.13

  An app that pins System.Text.Json below 10.0.13 gets build error NU1605 until it raises the pin.

## [1.0.2](https://github.com/anthropics/anthropic-sdk-csharp/compare/Aws-v1.0.1...Aws-v1.0.2) (2026-11-19)

### Bug Fixes

* **aws:** send `User-Agent` with spaces and sign headers that have several values
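
A minimal sketch of the general SigV4 rule for a header with several values, using a hypothetical `CanonicalHeader` helper and a made-up header name rather than the SDK's code: lowercase the name, trim each value, collapse runs of spaces, and join the values with commas.

```csharp
using System;
using System.Collections.Generic;
using System.Linq;
using System.Text.RegularExpressions;

// Hypothetical helper for illustration; not the SDK's implementation.
static string CanonicalHeader(string name, IEnumerable<string> values)
{
    // Trim each value and collapse repeated spaces; keep the original order.
    var normalized = values.Select(v => Regex.Replace(v.Trim(), " +", " "));
    return name.ToLowerInvariant() + ":" + string.Join(",", normalized);
}

// "X-Example" is a made-up header name.
var line = CanonicalHeader("X-Example", new[] { "a", "  b   c " });
Console.WriteLine(line); // x-example:a,b c
```

The server recomputes the signature from the headers it receives, so the signed value has to agree with how the HTTP stack actually writes the header.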

## [1.0.1](https://github.com/anthropics/anthropic-sdk-csharp/compare/Aws-v1.0.0...Aws-v1.0.1) (2026-11-16)

### Bug Fixes

* **aws:** format SigV4 dates with the invariant culture
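
A minimal sketch of why the culture matters, assuming a hypothetical `AmzDate` helper (not part of the SDK). Without an explicit culture, `ToString` uses the current culture's calendar, so a culture such as `th-TH`, which defaults to the Thai Buddhist calendar, can produce a non-Gregorian year in the timestamp.

```csharp
using System;
using System.Globalization;

// Hypothetical helper for illustration; not the SDK's implementation.
// Formats a UTC time as the SigV4 timestamp (yyyyMMddTHHmmssZ), always Gregorian.
static string AmzDate(DateTime utc) =>
    utc.ToString("yyyyMMdd'T'HHmmss'Z'", CultureInfo.InvariantCulture);

var stamp = AmzDate(new DateTime(2026, 11, 16, 9, 30, 0, DateTimeKind.Utc));
Console.WriteLine(stamp); // 20261116T093000Z
```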

## [1.0.0](https://github.com/anthropics/anthropic-sdk-csharp/compare/Aws-v0.7.0...Aws-v1.0.0) (2026-10-21)

### ⚠ BREAKING CHANGES

* **api:** add support for new API version 2026-10-21

### Features

* **api:** add support for new API version 2026-10-21

## [0.7.0](https://github.com/anthropics/anthropic-sdk-csharp/compare/Aws-v0.6.0...Aws-v0.7.0) (2026-10-20)

### Features

* **aws:** throw `NotSupportedException` for `UserProfiles.ActionUrls` requests on `AnthropicAwsClient`, because the AWS gateway doesn't support them

## [0.6.0](https://github.com/anthropics/anthropic-sdk-csharp/compare/Aws-v0.5.3...Aws-v0.6.0) (2026-10-14)

### Features

* **client:** add native support for OpenTelemetry tracing

  To collect the SDK's spans, add the `com.anthropic.sdk.csharp*` source to your tracer provider. To disable tracing, initialize the client with `OpenTelemetry = false` or set `ANTHROPIC_OPEN_TELEMETRY=false` in the environment. Learn more in the [documentation](https://platform.claude.com/docs/en/manage-claude/opentelemetry/sdk).
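
A minimal sketch of the tracer provider setup, assuming the `OpenTelemetry` and `OpenTelemetry.Exporter.Console` NuGet packages are installed. The console exporter is only an illustrative choice; any exporter can take its place.

```csharp
using OpenTelemetry;
using OpenTelemetry.Trace;

// Assumption: the OpenTelemetry and OpenTelemetry.Exporter.Console packages are referenced.
using var tracerProvider = Sdk.CreateTracerProviderBuilder()
    .AddSource("com.anthropic.sdk.csharp*") // wildcard matches every source with this prefix
    .AddConsoleExporter()                   // illustrative exporter that prints spans
    .Build();

// Make client calls while tracerProvider is alive; disposing it stops collection.
```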

## 0.5.3 (2026-08-27)

Full Changelog: [Aws-v0.5.2...Aws-v0.5.3](https://github.com/anthropics/anthropic-sdk-csharp/compare/Aws-v0.5.2...Aws-v0.5.3)

### Bug Fixes

* **aws,bedrock:** sign every value of repeated query keys ([#197](https://github.com/anthropics/anthropic-sdk-csharp/issues/197)) ([f7aee66](https://github.com/anthropics/anthropic-sdk-csharp/commit/f7aee665abf6e810afa2167bd1e9650b3ffeca6d))
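
A minimal sketch of the general SigV4 canonical query rule, assuming a hypothetical `CanonicalQuery` helper and made-up parameter names: keep every key/value pair, URI-encode both parts, then sort by key and, for repeated keys, by value.

```csharp
using System;
using System.Collections.Generic;
using System.Linq;

// Hypothetical helper for illustration; not the SDK's implementation.
static string CanonicalQuery(IEnumerable<(string Key, string Value)> pairs) =>
    string.Join("&", pairs
        // Encode first so the sort runs on the encoded text.
        .Select(p => (Key: Uri.EscapeDataString(p.Key), Value: Uri.EscapeDataString(p.Value)))
        .OrderBy(p => p.Key, StringComparer.Ordinal)
        .ThenBy(p => p.Value, StringComparer.Ordinal)
        .Select(p => p.Key + "=" + p.Value));

// "tag" and "limit" are made-up parameter names.
var query = CanonicalQuery(new[] { ("tag", "b"), ("limit", "20"), ("tag", "a") });
Console.WriteLine(query); // limit=20&tag=a&tag=b
```

A sequence of pairs is used instead of a `Dictionary<string, string>`, which can hold only one value per key.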

## 0.5.2 (2026-08-19)

Full Changelog: [Aws-v0.5.1...Aws-v0.5.2](https://github.com/anthropics/anthropic-sdk-csharp/compare/Aws-v0.5.1...Aws-v0.5.2)

### Bug Fixes

* suppress environment-resolved first-party credentials in Vertex, AWS, and Mantle clients ([#153](https://github.com/anthropics/anthropic-sdk-csharp/issues/153)) ([e955dfe](https://github.com/anthropics/anthropic-sdk-csharp/commit/e955dfef3cc11cdc03991c6b32ff497b24766550))

## 0.5.1 (2026-06-24)

Full Changelog: [Aws-v0.5.0...Aws-v0.5.1](https://github.com/anthropics/anthropic-sdk-csharp/compare/Aws-v0.5.0...Aws-v0.5.1)

### Chores

* **internal:** add lock file ([#63](https://github.com/anthropics/anthropic-sdk-csharp/issues/63)) ([6a75efb](https://github.com/anthropics/anthropic-sdk-csharp/commit/6a75efbe17fc5741cd809bcb6d4ce4514eb0fd37))

## 0.5.0 (2026-06-09)

Full Changelog: [Aws-v0.4.0...Aws-v0.5.0](https://github.com/anthropics/anthropic-sdk-csharp/compare/Aws-v0.4.0...Aws-v0.5.0)

### Features

* **api:** add support for claude-mythos-5 and claude-fable-5, along with server-side fallbacks on refusal ([a9d68ed](https://github.com/anthropics/anthropic-sdk-csharp/commit/a9d68ed7e6b023429943e8f9662a7d45bc407890))
* **client:** add client-side fallbacks middleware for API providers that do not support server-side fallbacks ([a9d68ed](https://github.com/anthropics/anthropic-sdk-csharp/commit/a9d68ed7e6b023429943e8f9662a7d45bc407890))

## 0.4.0 (2026-05-11)

Full Changelog: [Aws-v0.3.0...Aws-v0.4.0](https://github.com/anthropics/anthropic-sdk-csharp/compare/Aws-v0.3.0...Aws-v0.4.0)

### Features

* **aws:** add AWS client for Claude Platform on AWS ([321c71c](https://github.com/anthropics/anthropic-sdk-csharp/commit/321c71c184a16be4cc39e9943f2ec13babf91e34))


### Bug Fixes

* **aws,bedrock:** preserve multipart Content-Type and collapse multi-value headers in SigV4 signing; add SSO package deps ([#837](https://github.com/anthropics/anthropic-sdk-csharp/issues/837)) ([9aa2083](https://github.com/anthropics/anthropic-sdk-csharp/commit/9aa20832da1ad509afeeeb9d55bca84959672ef4))

## 0.3.0 (2026-05-05)

Full Changelog: [Aws-v0.2.2...Aws-v0.3.0](https://github.com/anthropics/anthropic-sdk-csharp/compare/Aws-v0.2.2...Aws-v0.3.0)

### Features

* **client:** add Workload Identity Federation, interactive OAuth, and auth profiles ([#832](https://github.com/anthropics/anthropic-sdk-csharp/issues/832)) ([cb1a18b](https://github.com/anthropics/anthropic-sdk-csharp/commit/cb1a18bd44f44838dd558ee5e74c40800f977703))


### Bug Fixes

* **client:** adjust credentials auth to be consistent with other SDKs ([#829](https://github.com/anthropics/anthropic-sdk-csharp/issues/829)) ([7dd7106](https://github.com/anthropics/anthropic-sdk-csharp/commit/7dd7106d73553e5768513d9aa3e8b3b523b789ee))

## 0.2.2 (2026-04-07)

Full Changelog: [Aws-v0.2.1...Aws-v0.2.2](https://github.com/anthropics/anthropic-sdk-csharp/compare/Aws-v0.2.1...Aws-v0.2.2)

### Chores

* **client:** internal updates ([744b690](https://github.com/anthropics/anthropic-sdk-csharp/commit/744b6906011c98fa8645caffffd6261ad07a55f9))

## 0.2.1 (2026-04-03)

Full Changelog: [Aws-v0.2.0...Aws-v0.2.1](https://github.com/anthropics/anthropic-sdk-csharp/compare/Aws-v0.2.0...Aws-v0.2.1)

### Chores

* **client:** internal updates ([744b690](https://github.com/anthropics/anthropic-sdk-csharp/commit/744b6906011c98fa8645caffffd6261ad07a55f9))

## 0.2.0 (2026-04-01)

Full Changelog: [Aws-v0.1.0...Aws-v0.2.0](https://github.com/anthropics/anthropic-sdk-csharp/compare/Aws-v0.1.0...Aws-v0.2.0)

### Features

* prepare AWS package ([#770](https://github.com/anthropics/anthropic-sdk-csharp/issues/770)) ([b10ef0f](https://github.com/anthropics/anthropic-sdk-csharp/commit/b10ef0fe5c8d2c64035da7f89182e0a903530d89))
